---
title: Claude Haiku 4.5
url: https://platform.claude.com/docs/en/models/haiku-4-5/overview
description: "Claude Haiku 4.5 reference: lifecycle status, model IDs on every platform, context window, output limits, pricing, and migration resources. Claude Haiku 4.5 is a legacy model; Claude Haiku 5.5 is the current Haiku model."
---

**Legacy.** Released October 15, 2025.

Claude Haiku 4.5 is still available, but consider migrating to Claude Haiku 5.5. [See Claude Haiku 5.5](https://platform.claude.com/docs/en/models/haiku-5-5/overview) · [Migrate to Claude Haiku 5.5](https://platform.claude.com/docs/en/models/haiku-5-5/migration-guide)

Model ID: `claude-haiku-4-5-20251001`

Context window: 200K tokens · Max output: 64K tokens · Input pricing: $1 / MTok · Output pricing: $5 / MTok

[Announcement](https://www.anthropic.com/news/claude-haiku-4-5)

## How it compares to the current lineup

| Model | Context | Max output | Price / MTok | Thinking | Default effort | Knowledge cutoff |
| :---- | :---- | :---- | :---- | :---- | :---- | :---- |
| [Claude Fable 5.2](https://platform.claude.com/docs/en/models/fable-5-2/overview) | 1M | 128K | $8 / $40 | Adaptive (always on) | `high` | Jun 2026 |
| [Claude Opus 5.6](https://platform.claude.com/docs/en/models/opus-5-6/overview) | 1M | 128K | $4 / $20 | Adaptive (always on) | `medium` | Oct 2026 |
| [Claude Sonnet 5.6](https://platform.claude.com/docs/en/models/sonnet-5-6/overview) | 1M | 128K | $2 / $10 | Adaptive (always on) | `medium` | Oct 2026 |
| [Claude Haiku 5.5](https://platform.claude.com/docs/en/models/haiku-5-5/overview) | 1M | 128K | From $0.10 / $0.50 | Adaptive | `medium` | Jun 2026 |
| **Claude Haiku 4.5** (this model) | 200K | 64K | $1 / $5 | Extended | — | Feb 2025 |

* **Context:** 1M tokens is roughly 555K words or 2.5M Unicode characters on the current tokenizer (introduced with Claude Opus 4.7). Earlier models fit about 750K words in 1M tokens; at that ratio, 200K tokens is roughly 150K words.
* **Max output:** The limit on the synchronous Messages API. On the Message Batches API, Claude Opus 5.5, Claude Opus 5, Claude Sonnet 5.5, Claude Sonnet 5, Claude Haiku 5.5, Claude Opus 4.8, Claude Opus 4.7, Claude Opus 4.6, and Claude Sonnet 4.6 support up to 300K output tokens with the `output-300k-2026-03-24` beta header.
* **Price / MTok:** Base input / output price per million tokens. Batch API requests are 50% off. Prompt cache reads cost 10% of the base input price (2.5% on Claude Fable 5.2, Claude Mythos 5.2, Claude Fable 5.1, and Claude Mythos 5.1; 5% on Claude Opus 5.6, Claude Opus 5.5, Claude Sonnet 5.6, and Claude Sonnet 5.5). See [Pricing](https://platform.claude.com/docs/en/about-claude/pricing) for the full list.
* **Thinking:** Adaptive thinking lets the model decide how much to think, steered by the effort parameter. Extended thinking is the manual mode on earlier models, where you set `budget_tokens` yourself.
* **Default effort:** The effort parameter’s default value on the Claude API. Models without a value don’t support the parameter.
* **Knowledge cutoff:** The reliable knowledge cutoff, meaning the date through which the model’s knowledge is most extensive and reliable.
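
The Context note implies that the same text uses more tokens on the current tokenizer than on the earlier one. A minimal sketch of that arithmetic follows, assuming the two ratios hold as rough averages; the labels and function names are hypothetical, and real counts vary with language and content.

```python
# Approximate words per 1M tokens, taken from the Context note.
# Assumption: these averages apply to your text. The labels are hypothetical.
WORDS_PER_MTOK = {"current": 555_000, "earlier": 750_000}


def approx_words(tokens: int, tokenizer: str) -> int:
    """Estimate how many words fit in a token budget (rounded down)."""
    return tokens * WORDS_PER_MTOK[tokenizer] // 1_000_000


def approx_tokens(words: int, tokenizer: str) -> int:
    """Estimate how many tokens a word count needs (rounded down)."""
    return words * 1_000_000 // WORDS_PER_MTOK[tokenizer]


# A 200K-token window at the earlier ratio.
print(approx_words(200_000, "earlier"))   # 150000
# The same number of words at the current ratio.
print(approx_tokens(150_000, "current"))  # 270270
```

At these ratios, the same text takes about 35% more tokens on the current tokenizer, which is worth factoring in when you compare per-token prices across the table.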

## Specifications

### Model IDs

| Platform | Model ID |
| :---- | :---- |
| Claude API | `claude-haiku-4-5-20251001` |
| Claude API alias | `claude-haiku-4-5` |
| [Amazon Bedrock](https://platform.claude.com/docs/en/build-with-claude/claude-in-amazon-bedrock) | `anthropic.claude-haiku-4-5` |
| [Amazon Bedrock (bedrock-runtime)](https://platform.claude.com/docs/en/build-with-claude/claude-on-amazon-bedrock-legacy) | `global.anthropic.claude-haiku-4-5-20251001-v1:0` |
| [Claude Models on Google Cloud (Google managed)](https://platform.claude.com/docs/en/build-with-claude/claude-models-on-google-cloud/google-managed) | `claude-haiku-4-5@20251001` |
| [Microsoft Foundry](https://platform.claude.com/docs/en/build-with-claude/claude-in-microsoft-foundry) | `claude-haiku-4-5` |
| [Claude Platform on AWS](https://platform.claude.com/docs/en/build-with-claude/claude-platform-on-aws) | `claude-haiku-4-5` |
| [Claude Models on Google Cloud (Anthropic managed)](https://platform.claude.com/docs/en/build-with-claude/claude-models-on-google-cloud/anthropic-managed) | `claude-haiku-4-5-20251001` |
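
Because the ID format differs by platform, an application that runs on more than one of them can keep the IDs in a single lookup. The sketch below copies the IDs from the table; the platform keys and helper names are hypothetical, not values any SDK defines.

```python
# IDs are copied from the table. The keys are hypothetical labels.
MODEL_IDS = {
    "claude_api": "claude-haiku-4-5-20251001",
    "claude_api_alias": "claude-haiku-4-5",
    "bedrock": "anthropic.claude-haiku-4-5",
    "bedrock_runtime": "global.anthropic.claude-haiku-4-5-20251001-v1:0",
    "google_cloud_google_managed": "claude-haiku-4-5@20251001",
    "foundry": "claude-haiku-4-5",
    "claude_platform_aws": "claude-haiku-4-5",
    "google_cloud_anthropic_managed": "claude-haiku-4-5-20251001",
}


def model_id(platform: str) -> str:
    """Return the Claude Haiku 4.5 ID for a platform label."""
    try:
        return MODEL_IDS[platform]
    except KeyError:
        raise ValueError(f"unknown platform: {platform!r}") from None


def names_snapshot(identifier: str) -> bool:
    """Return True if the ID contains the 20251001 snapshot date."""
    return "20251001" in identifier


print(model_id("google_cloud_google_managed"))  # claude-haiku-4-5@20251001
print(names_snapshot(model_id("foundry")))      # False
```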

### Pricing

| Feature | Value |
| :---- | :---- |
| Input | $1 / MTok |
| Output | $5 / MTok |
| [5m cache write](https://platform.claude.com/docs/en/build-with-claude/prompt-caching) | $1.25 / MTok |
| [1h cache write](https://platform.claude.com/docs/en/build-with-claude/prompt-caching) | $2 / MTok |
| [Cache read](https://platform.claude.com/docs/en/build-with-claude/prompt-caching) | $0.10 / MTok |
| [Batch API](https://platform.claude.com/docs/en/build-with-claude/batch-processing) | 50% discount on input and output |

[Full price list](https://platform.claude.com/docs/en/about-claude/pricing)
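
To show how these rates combine, here is a rough cost estimator. The token category names and `estimate_cost` are hypothetical. Batch API requests are 50% off, so the estimator halves the rates when `batch` is set.

```python
from decimal import Decimal

# USD per million tokens, from the pricing table. The keys are hypothetical.
PRICE_PER_MTOK = {
    "input": Decimal("1"),
    "output": Decimal("5"),
    "cache_write_5m": Decimal("1.25"),
    "cache_write_1h": Decimal("2"),
    "cache_read": Decimal("0.10"),
}


def estimate_cost(tokens: dict[str, int], batch: bool = False) -> Decimal:
    """Return the estimated USD cost for token counts keyed by category."""
    total = Decimal(0)
    for kind, count in tokens.items():
        price = PRICE_PER_MTOK[kind]
        if batch:  # Batch API requests are 50% off.
            price /= 2
        total += price * count
    return total / 1_000_000


request = {"input": 2_000, "output": 500, "cache_read": 50_000}
print(f"${estimate_cost(request):.4f}")  # $0.0095

bulk = {"input": 1_000_000, "output": 1_000_000}
print(f"${estimate_cost(bulk, batch=True):.2f}")  # $3.00
```

At these rates, a 5m cache write pays off on the second use of a prompt prefix ($1.35 versus $2 per MTok uncached), and a 1h cache write pays off on the third ($2.20 versus $3).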

### Capabilities

| Feature | Value |
| :---- | :---- |
| [Context window](https://platform.claude.com/docs/en/build-with-claude/context-windows) | 200K tokens |
| Max output | 64K tokens |
| [Thinking](https://platform.claude.com/docs/en/build-with-claude/thinking) | Extended |
| [Default effort](https://platform.claude.com/docs/en/build-with-claude/effort) | Not supported |
| Input → output | Text and images → text |
| Reliable knowledge cutoff | Feb 2025 |
| Training data cutoff | Jul 2025 |
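
As an illustration of these capabilities, the sketch below builds a request body with an image and a text prompt and checks the output limit before sending. It assumes that 64K means 64,000 tokens and that the Messages API accepts base64 image blocks in the shape shown; `image_request` is a hypothetical helper.

```python
import base64

MAX_OUTPUT_TOKENS = 64_000  # Assumption: "64K" means 64,000 tokens.


def image_request(png_bytes: bytes, question: str, max_tokens: int = 1024) -> dict:
    """Hypothetical helper: build a request body with one PNG and one prompt."""
    if not 1 <= max_tokens <= MAX_OUTPUT_TOKENS:
        raise ValueError(f"max_tokens must be between 1 and {MAX_OUTPUT_TOKENS}")
    image_block = {  # Assumed block shape; confirm in the Messages API reference.
        "type": "image",
        "source": {
            "type": "base64",
            "media_type": "image/png",
            "data": base64.b64encode(png_bytes).decode("ascii"),
        },
    }
    # No effort setting is included because this model doesn't support it.
    return {
        "model": "claude-haiku-4-5-20251001",
        "max_tokens": max_tokens,
        "messages": [
            {
                "role": "user",
                "content": [image_block, {"type": "text", "text": question}],
            }
        ],
    }


# Placeholder bytes stand in for the contents of a real PNG file.
body = image_request(b"placeholder", "Describe this image.")
print([block["type"] for block in body["messages"][0]["content"]])  # ['image', 'text']
```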

### Availability

| Feature | Value |
| :---- | :---- |
| [Status](https://platform.claude.com/docs/en/about-claude/model-deprecations) | Active (legacy) |
| Released | October 15, 2025 |
| Retirement | Not sooner than October 15, 2026 |
| Platforms | Claude API, [Amazon Bedrock](https://platform.claude.com/docs/en/build-with-claude/claude-in-amazon-bedrock), [Amazon Bedrock (bedrock-runtime)](https://platform.claude.com/docs/en/build-with-claude/claude-on-amazon-bedrock-legacy), [Claude Models on Google Cloud (Google managed)](https://platform.claude.com/docs/en/build-with-claude/claude-models-on-google-cloud/google-managed), [Microsoft Foundry](https://platform.claude.com/docs/en/build-with-claude/claude-in-microsoft-foundry), [Claude Platform on AWS](https://platform.claude.com/docs/en/build-with-claude/claude-platform-on-aws), [Claude Models on Google Cloud (Anthropic managed)](https://platform.claude.com/docs/en/build-with-claude/claude-models-on-google-cloud/anthropic-managed) |
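
The retirement date above is a lower bound, not a scheduled shutdown. One possible way to use it is a reminder in a build or monitoring job, sketched here; the function names and the 90-day warning window are assumptions.

```python
from datetime import date

# Earliest possible retirement date from the table; actual retirement may be later.
EARLIEST_RETIREMENT = date(2026, 10, 15)


def days_remaining(today: date) -> int:
    """Return days until the earliest retirement date (negative once it passes)."""
    return (EARLIEST_RETIREMENT - today).days


def should_plan_migration(today: date, window_days: int = 90) -> bool:
    """Return True inside the warning window. Assumption: 90 days suits your team."""
    return days_remaining(today) <= window_days


print(days_remaining(date(2026, 9, 15)))         # 30
print(should_plan_migration(date(2026, 9, 15)))  # True
```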

## Good to know

* `claude-haiku-4-5` is a convenience alias that resolves to the pinned snapshot `claude-haiku-4-5-20251001`. See [Model IDs and versioning](https://platform.claude.com/docs/en/about-claude/models/model-ids-and-versions).
* Claude Haiku 4.5 uses manual extended thinking (`thinking.type: "enabled"`), not adaptive thinking.
* Query limits and capabilities programmatically with the [Models API](https://platform.claude.com/docs/en/api/models/list).
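
The points above can be sketched with the standard library: one request looks up the alias through the Models API, and another turns on manual extended thinking. The thinking budget must be at least 1,024 tokens and less than `max_tokens`; the helper names are hypothetical.

```python
import json
import os
import urllib.request

API_BASE = "https://api.anthropic.com/v1"


def build_request(path: str, api_key: str, body=None) -> urllib.request.Request:
    """Hypothetical helper: GET when body is None, otherwise POST it as JSON."""
    headers = {"x-api-key": api_key, "anthropic-version": "2026-10-21"}
    data = None
    if body is not None:
        headers["content-type"] = "application/json"
        data = json.dumps(body).encode("utf-8")
    return urllib.request.Request(API_BASE + path, data=data, headers=headers)


def thinking_body(prompt: str, budget_tokens: int, max_tokens: int) -> dict:
    """Hypothetical helper: a request body with manual extended thinking."""
    # The budget must be at least 1,024 and below max_tokens.
    if not 1024 <= budget_tokens < max_tokens:
        raise ValueError("need 1024 <= budget_tokens < max_tokens")
    return {
        "model": "claude-haiku-4-5-20251001",  # Pinned snapshot, not the alias.
        "max_tokens": max_tokens,
        "thinking": {"type": "enabled", "budget_tokens": budget_tokens},
        "messages": [{"role": "user", "content": prompt}],
    }


# Network calls run only when an API key is present in the environment.
key = os.environ.get("ANTHROPIC_API_KEY")
if key:
    lookup = build_request("/models/claude-haiku-4-5", key)
    with urllib.request.urlopen(lookup) as response:
        print(json.load(response))  # Metadata for the model behind the alias.

    payload = thinking_body("Is 1,001 prime?", budget_tokens=2048, max_tokens=4096)
    with urllib.request.urlopen(build_request("/messages", key, payload)) as response:
        for block in json.load(response)["content"]:
            if block["type"] == "text":  # Skip thinking blocks; print the answer.
                print(block["text"])
```

The message request uses the pinned snapshot so the model it targets is explicit in your code.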

## Resources

<CardGroup cols={3}>
  <Card title="Migrate to Claude Haiku 5.5" icon="arrows-left-right" href="https://platform.claude.com/docs/en/models/haiku-5-5/migration-guide">
    What changes when moving from Claude Haiku 4.5 to Claude Haiku 5.5.
  </Card>

  <Card title="Claude Haiku 5.5" icon="arrow-right" href="https://platform.claude.com/docs/en/models/haiku-5-5/overview">
    The current Haiku model: overview, specs, and resources.
  </Card>

  <Card title="Extended thinking" icon="brain" href="https://platform.claude.com/docs/en/build-with-claude/extended-thinking">
    Claude Haiku 4.5 supports manual extended thinking with `budget_tokens`.
  </Card>
</CardGroup>

## Reference

<CardGroup cols={3}>
  <Card title="System prompt" icon="text" href="https://platform.claude.com/docs/en/release-notes/system-prompts/overview#claude-haiku-4-5">
    The system prompt Claude Haiku 4.5 uses on claude.ai and in the Claude apps.
  </Card>

  <Card title="System card" icon="file" href="https://www.anthropic.com/claude-haiku-4-5-system-card">
    Safety evaluations and deployment decisions for Claude Haiku 4.5.
  </Card>

  <Card title="Pricing" icon="coins" href="https://platform.claude.com/docs/en/about-claude/pricing">
    Full price list, including batch discounts and prompt caching rates.
  </Card>

  <Card title="Model IDs and versioning" icon="fingerprint" href="https://platform.claude.com/docs/en/about-claude/models/model-ids-and-versions">
    How model IDs, aliases, and pinned snapshots work.
  </Card>

  <Card title="Model deprecations" icon="clock" href="https://platform.claude.com/docs/en/about-claude/model-deprecations">
    Lifecycle status and retirement commitments for every Claude model.
  </Card>

  <Card title="Amazon Bedrock (bedrock-runtime)" icon="cloud" href="https://platform.claude.com/docs/en/build-with-claude/claude-on-amazon-bedrock-legacy">
    Claude Haiku 4.5 is also available on the `bedrock-runtime` endpoint (the InvokeModel and Converse APIs), which uses Bedrock-style model IDs.
  </Card>
</CardGroup>